---
title: Claude Sonnet 4.6
url: https://platform.claude.com/docs/en/models/sonnet-4-6/overview
description: "Claude Sonnet 4.6 reference: lifecycle status, model IDs on every platform, context window, output limits, pricing, and migration resources. Claude Sonnet 4.6 is a legacy model; Claude Sonnet 5.6 is the current Sonnet model."
---

**Legacy.** Released February 17, 2026.

Claude Sonnet 4.6 is still available, but consider migrating to Claude Sonnet 5.6. [See Claude Sonnet 5.6](https://platform.claude.com/docs/en/models/sonnet-5-6/overview) · [Migrate to Claude Sonnet 5.6](https://platform.claude.com/docs/en/models/sonnet-5-6/migration-guide#migrating-from-claude-sonnet-4-6)

Model ID: `claude-sonnet-4-6`

Context window: 1M tokens · Max output: 128K tokens · Input pricing: $3 / MTok · Output pricing: $15 / MTok

[Announcement](https://www.anthropic.com/news/claude-sonnet-4-6)

## How it compares to the current lineup

| Model | Context | Max output | Price / MTok | Thinking | Default effort | Knowledge cutoff |
| :---- | :---- | :---- | :---- | :---- | :---- | :---- |
| [Claude Fable 5.2](https://platform.claude.com/docs/en/models/fable-5-2/overview) | 1M | 128K | $8 / $40 | Adaptive (always on) | `high` | Jun 2026 |
| [Claude Opus 5.6](https://platform.claude.com/docs/en/models/opus-5-6/overview) | 1M | 128K | $4 / $20 | Adaptive (always on) | `medium` | Oct 2026 |
| [Claude Sonnet 5.6](https://platform.claude.com/docs/en/models/sonnet-5-6/overview) | 1M | 128K | $2 / $10 | Adaptive (always on) | `medium` | Oct 2026 |
| **Claude Sonnet 4.6** (this model) | 1M | 128K | $3 / $15 | Adaptive (extended deprecated) | `high` | Aug 2025 |
| [Claude Haiku 5.5](https://platform.claude.com/docs/en/models/haiku-5-5/overview) | 1M | 128K | From $0.10 / $0.50 | Adaptive | `medium` | Jun 2026 |

* **Context:** 1M tokens is roughly 555k words or 2.5M Unicode characters on the current tokenizer (introduced with Claude Opus 4.7). Models that predate it fit about 750k words in 1M tokens; at that ratio, 200k tokens is roughly 150k words.
* **Max output:** Synchronous Messages API limit. On the Message Batches API, Claude Opus 5.5, Claude Opus 5, Claude Sonnet 5.5, Claude Sonnet 5, Claude Haiku 5.5, Claude Opus 4.8, Claude Opus 4.7, Claude Opus 4.6, and Claude Sonnet 4.6 support up to 300K output tokens with the `output-300k-2026-03-24` beta header.
* **Price / MTok:** Base price per million tokens, shown as input / output. Batch API requests are 50% off. Prompt caching reads cost 10% of the base input price (2.5% on Claude Fable 5.2, Claude Mythos 5.2, Claude Fable 5.1, and Claude Mythos 5.1; 5% on Claude Opus 5.6, Claude Opus 5.5, Claude Sonnet 5.6, and Claude Sonnet 5.5). See [Pricing](https://platform.claude.com/docs/en/about-claude/pricing) for the full list.
* **Thinking:** Adaptive thinking lets the model decide how much to think, steered by effort. Extended thinking is the manual `budget_tokens` mode from earlier models; it is deprecated on Claude Sonnet 4.6.
* **Default effort:** The default value of the effort parameter on the Claude API. Models without a value don’t support the parameter.
* **Knowledge cutoff:** The reliable knowledge cutoff, meaning the date through which the model’s knowledge is most extensive and reliable.
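
The word ratios in the Context note mean the same text can fit in 1M tokens on one tokenizer and overflow it on the other. The following is a minimal sketch of that arithmetic, assuming the ratios scale linearly with text length. The helper names and the `"current"` and `"earlier"` labels are hypothetical.

```python
# Approximate words that fit in 1M tokens, taken from the Context note.
# The dictionary keys are hypothetical labels, not API values.
WORDS_PER_MILLION_TOKENS = {"current": 555_000, "earlier": 750_000}
CONTEXT_WINDOW = 1_000_000


def estimate_tokens(words: int, tokenizer: str) -> int:
    """Hypothetical helper: estimate tokens for a word count, rounded up."""
    # Assumption: the words-per-token ratio is constant across the text.
    ratio = WORDS_PER_MILLION_TOKENS[tokenizer]
    return -(-words * 1_000_000 // ratio)  # integer ceiling division


def fits_in_context(words: int, tokenizer: str) -> bool:
    """Hypothetical helper: True if the estimate is within the 1M window."""
    return estimate_tokens(words, tokenizer) <= CONTEXT_WINDOW


print(estimate_tokens(150_000, "earlier"))  # 200000
print(fits_in_context(600_000, "earlier"))  # True
print(fits_in_context(600_000, "current"))  # False
```

Actual token counts depend on the text, so treat the result as a rough planning figure.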

## Specifications

### Model IDs

| Platform | Model ID |
| :---- | :---- |
| Claude API | `claude-sonnet-4-6` |
| [Amazon Bedrock (bedrock-runtime)](https://platform.claude.com/docs/en/build-with-claude/claude-on-amazon-bedrock-legacy) | `global.anthropic.claude-sonnet-4-6` |
| [Claude Models on Google Cloud (Google managed)](https://platform.claude.com/docs/en/build-with-claude/claude-models-on-google-cloud/google-managed) | `claude-sonnet-4-6` |
| [Microsoft Foundry](https://platform.claude.com/docs/en/build-with-claude/claude-in-microsoft-foundry) | `claude-sonnet-4-6` |
| [Claude Platform on AWS](https://platform.claude.com/docs/en/build-with-claude/claude-platform-on-aws) | `claude-sonnet-4-6` |
| [Claude Models on Google Cloud (Anthropic managed)](https://platform.claude.com/docs/en/build-with-claude/claude-models-on-google-cloud/anthropic-managed) | `claude-sonnet-4-6` |
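
Only Amazon Bedrock (`bedrock-runtime`) uses a different ID, so code that targets several platforms can resolve the ID in one place. This is a minimal sketch: the model IDs come from the table, while the platform keys and the `model_id` helper are hypothetical.

```python
# Model IDs from the table. The keys are hypothetical labels for each platform.
MODEL_IDS = {
    "claude-api": "claude-sonnet-4-6",
    "bedrock-runtime": "global.anthropic.claude-sonnet-4-6",
    "google-cloud-google-managed": "claude-sonnet-4-6",
    "microsoft-foundry": "claude-sonnet-4-6",
    "claude-platform-on-aws": "claude-sonnet-4-6",
    "google-cloud-anthropic-managed": "claude-sonnet-4-6",
}


def model_id(platform: str) -> str:
    """Hypothetical helper: return the Claude Sonnet 4.6 ID for a platform."""
    if platform not in MODEL_IDS:
        # Fail loudly instead of falling back to an ID the platform may reject.
        raise ValueError(f"unknown platform: {platform}")
    return MODEL_IDS[platform]


print(model_id("bedrock-runtime"))  # global.anthropic.claude-sonnet-4-6
```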

### Pricing

| Feature | Value |
| :---- | :---- |
| Input | $3 / MTok |
| Output | $15 / MTok |
| [5m cache write](https://platform.claude.com/docs/en/build-with-claude/prompt-caching) | $3.75 / MTok |
| [1h cache write](https://platform.claude.com/docs/en/build-with-claude/prompt-caching) | $6 / MTok |
| [Cache read](https://platform.claude.com/docs/en/build-with-claude/prompt-caching) | $0.30 / MTok |
| [Batch API](https://platform.claude.com/docs/en/build-with-claude/batch-processing) | 50% discount on input and output |

[Full price list](https://platform.claude.com/docs/en/about-claude/pricing)
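
The rates in the pricing table combine into a cost estimate by multiplying each token count by its per-million price. The sketch below applies the Batch API discount to a request that has only input and output tokens. The category names and `estimate_cost` are hypothetical.

```python
from decimal import Decimal

# USD per million tokens, from the pricing table. The keys are hypothetical.
PRICE_PER_MTOK = {
    "input": Decimal("3"),
    "output": Decimal("15"),
    "cache_write_5m": Decimal("3.75"),
    "cache_write_1h": Decimal("6"),
    "cache_read": Decimal("0.30"),
}


def estimate_cost(tokens: dict[str, int]) -> Decimal:
    """Hypothetical helper: sum the USD cost over token categories."""
    total = Decimal(0)
    for category, count in tokens.items():
        rate = PRICE_PER_MTOK[category]
        total += rate * count / 1_000_000
    return total


request = {"input": 100_000, "output": 2_000}
print(f"{estimate_cost(request):.3f}")      # 0.330
# Batch API: 50% discount on input and output.
print(f"{estimate_cost(request) / 2:.3f}")  # 0.165

# Ten requests sharing a 100k-token prefix, counting only the prefix.
# Assumption: all nine repeat requests hit the 5m cache.
uncached = estimate_cost({"input": 10 * 100_000})
cached = estimate_cost({"cache_write_5m": 100_000, "cache_read": 9 * 100_000})
print(f"{uncached:.3f} vs {cached:.3f}")  # 3.000 vs 0.645
```

At these rates, a 5m cache write costs less than resending the prefix after one cache read ($4.05 vs. $6 / MTok for two requests), and a 1h cache write does so after two reads ($6.60 vs. $9 / MTok for three requests).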

### Capabilities

| Feature | Value |
| :---- | :---- |
| [Context window](https://platform.claude.com/docs/en/build-with-claude/context-windows) | 1M tokens |
| Max output | 128K tokens |
| [Max output (Batch API, beta)](https://platform.claude.com/docs/en/build-with-claude/batch-processing#extended-output-beta) | 300K tokens |
| [Thinking](https://platform.claude.com/docs/en/build-with-claude/thinking) | Adaptive (extended deprecated) |
| [Default effort](https://platform.claude.com/docs/en/build-with-claude/effort) | `high` |
| Input → output | Text and images → text |
| Reliable knowledge cutoff | Aug 2025 |
| Training data cutoff | Jan 2026 |
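
The two output limits, the thinking mode, and the default effort all surface when you build a request. This minimal sketch assembles a payload without sending it. It assumes 128K and 300K mean 128,000 and 300,000 tokens. The header name `anthropic-beta`, the fields `max_tokens`, `messages`, `thinking`, `output_config`, `requests`, `custom_id`, and `params` are assumptions to check against the API reference, and `build_request` is a hypothetical helper.

```python
import json

MODEL_ID = "claude-sonnet-4-6"
SYNC_MAX_OUTPUT = 128_000   # assumption: 128K means 128,000 tokens
BATCH_MAX_OUTPUT = 300_000  # assumption: 300K means 300,000 tokens
EXTENDED_OUTPUT_BETA = "output-300k-2026-03-24"


def build_request(prompt: str, max_tokens: int, batch: bool = False):
    """Hypothetical helper: return (extra_headers, body) for one request."""
    limit = BATCH_MAX_OUTPUT if batch else SYNC_MAX_OUTPUT
    if not 0 < max_tokens <= limit:
        raise ValueError(f"max_tokens must be between 1 and {limit}")

    headers = {}
    if max_tokens > SYNC_MAX_OUTPUT:
        # Reachable only for batch requests. The header name is an assumption.
        headers["anthropic-beta"] = EXTENDED_OUTPUT_BETA

    # Assumption: these field names match the Messages API.
    params = {
        "model": MODEL_ID,
        "max_tokens": max_tokens,
        "thinking": {"type": "adaptive"},
        "output_config": {"effort": "high"},  # same as the default effort
        "messages": [{"role": "user", "content": prompt}],
    }
    if not batch:
        return headers, params

    # Assumption: this is the Message Batches wrapper; the ID is a placeholder.
    return headers, {"requests": [{"custom_id": "request-1", "params": params}]}


headers, body = build_request("Draft the full report.", 200_000, batch=True)
print(headers)  # {'anthropic-beta': 'output-300k-2026-03-24'}
print(json.dumps(body, indent=2))
```

The sketch adds the beta header only when the request exceeds the synchronous limit. Authentication and version headers are omitted.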

### Availability

| Feature | Value |
| :---- | :---- |
| [Status](https://platform.claude.com/docs/en/about-claude/model-deprecations) | Active (legacy) |
| Released | February 17, 2026 |
| Retirement | Not sooner than February 17, 2027 |
| Platforms | Claude API, [Amazon Bedrock (bedrock-runtime)](https://platform.claude.com/docs/en/build-with-claude/claude-on-amazon-bedrock-legacy), [Claude Models on Google Cloud (Google managed)](https://platform.claude.com/docs/en/build-with-claude/claude-models-on-google-cloud/google-managed), [Microsoft Foundry](https://platform.claude.com/docs/en/build-with-claude/claude-in-microsoft-foundry), [Claude Platform on AWS](https://platform.claude.com/docs/en/build-with-claude/claude-platform-on-aws), [Claude Models on Google Cloud (Anthropic managed)](https://platform.claude.com/docs/en/build-with-claude/claude-models-on-google-cloud/anthropic-managed) |
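
The retirement entry is a lower bound, not a scheduled date, so it tells you the minimum time left to migrate. A minimal sketch of that check follows; the helper names and the 90-day lead time are hypothetical.

```python
from datetime import date

# "Not sooner than February 17, 2027", from the availability table.
EARLIEST_RETIREMENT = date(2027, 2, 17)


def minimum_days_left(today: date) -> int:
    """Hypothetical helper: days until the earliest retirement date, at least 0."""
    return max(0, (EARLIEST_RETIREMENT - today).days)


def should_start_migration(today: date, lead_days: int = 90) -> bool:
    """Hypothetical helper: the 90-day default is an arbitrary example."""
    return minimum_days_left(today) <= lead_days


print(minimum_days_left(date(2026, 2, 17)))      # 365
print(should_start_migration(date(2027, 1, 1)))  # True
```

A result of 0 means only that the earliest date has been reached, not that the model has been retired.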

## Resources

<CardGroup cols={3}>
  <Card title="Migrate to Claude Sonnet 5.6" icon="arrows-left-right" href="https://platform.claude.com/docs/en/models/sonnet-5-6/migration-guide#migrating-from-claude-sonnet-4-6">
    What changes when moving from Claude Sonnet 4.6 to Claude Sonnet 5.6.
  </Card>

  <Card title="Claude Sonnet 5.6" icon="arrow-right" href="https://platform.claude.com/docs/en/models/sonnet-5-6/overview">
    The current Sonnet model: overview, specs, and resources.
  </Card>
</CardGroup>

## Reference

<CardGroup cols={3}>
  <Card title="System prompt" icon="text" href="https://platform.claude.com/docs/en/release-notes/system-prompts/overview#claude-sonnet-4-6">
    The system prompt Claude Sonnet 4.6 uses on claude.ai and the Claude apps.
  </Card>

  <Card title="System card" icon="file" href="https://www.anthropic.com/claude-sonnet-4-6-system-card">
    Safety evaluations and deployment decisions for Claude Sonnet 4.6.
  </Card>

  <Card title="Pricing" icon="coins" href="https://platform.claude.com/docs/en/about-claude/pricing">
    Full price list, including batch discounts and prompt caching rates.
  </Card>

  <Card title="Model IDs and versioning" icon="fingerprint" href="https://platform.claude.com/docs/en/about-claude/models/model-ids-and-versions">
    How model IDs, aliases, and pinned snapshots work.
  </Card>

  <Card title="Model deprecations" icon="clock" href="https://platform.claude.com/docs/en/about-claude/model-deprecations">
    Lifecycle status and retirement commitments for every Claude model.
  </Card>

  <Card title="Amazon Bedrock (bedrock-runtime)" icon="cloud" href="https://platform.claude.com/docs/en/build-with-claude/claude-on-amazon-bedrock-legacy">
    Claude Sonnet 4.6 is available through the `bedrock-runtime` endpoint (the InvokeModel and Converse APIs) and uses Bedrock-style model IDs.
  </Card>
</CardGroup>